# Claude Quickstarts Development Guide

## Conventions (all quickstarts)

- Name Anthropic SDK client instances `client` — e.g. `const client = new Anthropic();` in TypeScript, `client = Anthropic()` in Python. This applies to source files and code snippets in READMEs and guides alike.
- Never use the "CMA" acronym. Write "Managed Agents" or "Claude Managed Agents" in prose and comments, and spell it out in identifiers, file names, and log prefixes (e.g. `managed-agents.ts`, not `cma.ts`; `[managed-agent]`, not `[cma]`).
- Tag every Managed Agent a quickstart creates by setting `metadata.anthropic_cookbook` to `claude-quickstarts/<quickstart-directory>` (e.g. `claude-quickstarts/chat-sdk`) in `agent.yaml`, `ant apply` frontmatter, or the `agents.create` call. This is how we see which quickstarts people run. Apart from the `/` separator, use only lowercase letters, digits, and hyphens: a value in any other shape is ignored for attribution, with no error to warn you. Sessions inherit the tag from their agent, so you do not need to set it in session metadata.
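
Because a malformed tag is dropped silently, it can help to validate it before creating the agent. Here is a minimal sketch, assuming the character rule applies to the directory name after the `claude-quickstarts/` prefix. `cookbook_metadata` and `TAG_PATTERN` are hypothetical names, and the regex is one reading of the rule, not the attribution check itself.

```python
import re

# Assumption: one reading of the tagging rule, not the actual attribution check.
TAG_PATTERN = re.compile(r"claude-quickstarts/[a-z0-9-]+")


def cookbook_metadata(quickstart_directory: str) -> dict[str, str]:
    """Hypothetical helper: build the agent metadata, raising on a malformed tag."""
    tag = f"claude-quickstarts/{quickstart_directory}"
    # fullmatch rejects uppercase letters, underscores, extra slashes, and empty names.
    if TAG_PATTERN.fullmatch(tag) is None:
        raise ValueError(f"tag would be ignored for attribution: {tag!r}")
    return {"anthropic_cookbook": tag}


metadata = cookbook_metadata("chat-sdk")
# → {'anthropic_cookbook': 'claude-quickstarts/chat-sdk'}
```

Raising at build time turns a silent attribution miss (e.g. from `Chat_SDK`) into a visible failure.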

## Legal

- When you change a file that has a copyright notice, record the change in that subdirectory's `CHANGELOG.md` file.

## Computer-Use Demo

### Setup & Development

- **Setup environment**: `./setup.sh`
- **Build Docker**: `docker build . -t computer-use-demo:local`
- **Run container**: `docker run -e ANTHROPIC_API_KEY="$ANTHROPIC_API_KEY" -v "$(pwd)/computer_use_demo:/home/computeruse/computer_use_demo/" -v "$HOME/.anthropic:/home/computeruse/.anthropic" -p 5900:5900 -p 8501:8501 -p 6080:6080 -p 8080:8080 -it computer-use-demo:local`

### Testing & Code Quality

- **Lint**: `ruff check .`
- **Format**: `ruff format .`
- **Typecheck**: `pyright`
- **Run tests**: `pytest`
- **Run single test**: `pytest tests/path_to_test.py::test_name -v`
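
In the single-test command, the part before `::` is the test file and the part after it is the test function. A minimal sketch of a matching file follows; the path `tests/clamp_test.py`, the `clamp` function, and both test names are hypothetical and not part of the demo.

```python
# Hypothetical file: tests/clamp_test.py


def clamp(value: int, low: int, high: int) -> int:
    """Hypothetical function under test: limit value to the range [low, high]."""
    return max(low, min(value, high))


def test_clamp_upper_bound() -> None:
    # Values above the range are reduced to the upper bound.
    assert clamp(15, 0, 10) == 10


def test_clamp_lower_bound() -> None:
    # Values below the range are raised to the lower bound.
    assert clamp(-3, 0, 10) == 0
```

With that file in place, `pytest tests/clamp_test.py::test_clamp_upper_bound -v` runs only the first test.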

### Code Style

- **Python**: `snake_case` for functions and variables, `PascalCase` for classes
- **Imports**: Sort with isort, with `combine-as-imports` enabled
- **Error handling**: Raise the custom `ToolError` for tool errors
- **Types**: Add type annotations for all parameters and return values
- **Classes**: Use dataclasses and abstract base classes
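
These conventions can be seen together in one small module. This is a minimal sketch, not the demo's own tool code: the `ToolError` defined here is a stand-in for the project's class, and `BaseTool`, `EchoTool`, `EchoResult`, and `run` are hypothetical names.

```python
from abc import ABC, abstractmethod
from dataclasses import dataclass


class ToolError(Exception):
    """Stand-in for the project's custom ToolError; the real definition may differ."""


@dataclass(frozen=True)
class EchoResult:
    """Hypothetical result type: a dataclass holding the tool's output."""

    output: str


class BaseTool(ABC):
    """Hypothetical abstract base class that concrete tools implement."""

    @abstractmethod
    def run(self, input_text: str) -> EchoResult:
        """Execute the tool and return its result."""


class EchoTool(BaseTool):
    """Hypothetical tool that returns its input with surrounding whitespace removed."""

    def run(self, input_text: str) -> EchoResult:
        stripped_text = input_text.strip()
        if not stripped_text:
            # Report tool failures as ToolError rather than a generic exception.
            raise ToolError("input_text must not be empty")
        return EchoResult(output=stripped_text)


result = EchoTool().run("  hello  ")
# → EchoResult(output='hello')
```

A dedicated exception type lets callers catch tool failures without also swallowing unrelated bugs.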

## Customer Support Agent

### Setup & Development

- **Install dependencies**: `npm install`
- **Run dev server**: `npm run dev` (full UI)
- **UI variants**: `npm run dev:left` (left sidebar), `npm run dev:right` (right sidebar), `npm run dev:chat` (chat only)
- **Lint**: `npm run lint`
- **Build**: `npm run build` (full UI); see `package.json` for variants

### Code Style

- **TypeScript**: Strict mode with explicitly defined interfaces
- **Components**: Function components with React hooks
- **Formatting**: Follow the Next.js ESLint configuration
- **UI components**: Use the shadcn/ui component library

## Financial Data Analyst

### Setup & Development

- **Install dependencies**: `npm install`
- **Run dev server**: `npm run dev`
- **Lint**: `npm run lint`
- **Build**: `npm run build`

### Code Style

- **TypeScript**: Strict mode with explicit type definitions
- **Components**: Function components with type annotations
- **Visualization**: Use the Recharts library for data visualization
- **State management**: Use React hooks