# Claude Quickstarts

Claude Quickstarts is a collection of projects that help developers start building applications with the Claude API. Each quickstart is a foundation you can build on and customize for your own needs.

## Getting Started

To use these quickstarts, you'll need a Claude API key. If you don't have one yet, you can sign up for free at [console.anthropic.com](https://console.anthropic.com).

## Available Quickstarts

### Customer Support Agent

A customer support agent powered by Claude. This project demonstrates how to use Claude's natural language understanding and generation to build an AI-assisted customer support system with access to a knowledge base.

[Go to Customer Support Agent Quickstart](./customer-support-agent)

### Financial Data Analyst

A financial data analyst powered by Claude. This project demonstrates how to combine Claude with interactive data visualization to analyze financial data via chat.

[Go to Financial Data Analyst Quickstart](./financial-data-analyst)

### Computer Use Demo

An environment and tools that Claude can use to control a desktop computer. This project demonstrates Claude's computer use capabilities, including support for the latest `computer_toolset_20260801` toolset shape, where each computer action is a member tool the model calls by name.
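
As a rough illustration of what "a member tool the model calls by name" means on the host side, here is a minimal dispatch sketch. The action names (`left_click`, `type`) are members of the toolset; the handler functions and `run_tool` are this sketch's own helpers, and the real toolset defines its own argument schemas.

```python
from typing import Any, Callable


# Hypothetical handlers: they only describe the action instead of performing it.
def click(arguments: dict[str, Any]) -> str:
    return f"clicked with {arguments}"


def type_text(arguments: dict[str, Any]) -> str:
    return f"typed with {arguments}"


# One entry per member tool, keyed by the name the model uses.
MEMBER_TOOLS: dict[str, Callable[[dict[str, Any]], str]] = {
    "left_click": click,
    "type": type_text,
}


def run_tool(name: str, arguments: dict[str, Any]) -> str:
    """Look up a member tool by name and call it with the model's arguments."""
    handler = MEMBER_TOOLS.get(name)
    if handler is None:
        # Return an error string so the model can see the mistake and retry.
        return f"error: unknown tool {name!r}"
    return handler(arguments)
```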

[Go to Computer Use Demo Quickstart](./computer-use-demo)

### Computer Use Best Practices

A pedagogical, native-macOS reference implementation of a computer-use agent. Unlike the containerized Computer Use Demo, this project runs directly against the macOS desktop (run it in a VM!) and demonstrates common patterns for building more reliable and cost-effective computer-use agents: explicit tool definitions, correct image sizing and pruning, prompt caching, server-side compaction, batched tool calls, a sandboxed shell, and trajectory recording. It pairs with Anthropic's [computer-use best-practices guide](https://claude.com/blog/best-practices-for-computer-and-browser-use-with-claude).
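
Two of these patterns, image sizing and pruning, can be sketched in a few lines. This is a minimal sketch, using the model's maximum edge length and image token limit and a history of `{"type": ...}` dictionaries; the function names, the history shape, and the placeholder text are hypothetical and not taken from the project.

```python
import math
from typing import Any


def fit_size(width: int, height: int, max_edge: int, max_tokens: int) -> tuple[int, int]:
    """Shrink (never enlarge) so the image fits both max_edge and max_tokens."""

    def fits(w: int, h: int) -> bool:
        # One visual token for each 28x28 pixel patch.
        cols, rows = math.ceil(w / 28), math.ceil(h / 28)
        return cols * 28 <= max_edge and rows * 28 <= max_edge and cols * rows <= max_tokens

    if fits(width, height):
        return width, height
    if height > width:
        h, w = fit_size(height, width, max_edge, max_tokens)
        return w, h
    aspect = width / height
    lo, hi = 1, width  # lo always fits; hi never fits
    while lo + 1 < hi:
        mid = (lo + hi) // 2
        if fits(mid, max(round(mid / aspect), 1)):
            lo = mid
        else:
            hi = mid
    return lo, max(round(lo / aspect), 1)


def to_screen(
    x: int, y: int, original: tuple[int, int], resized: tuple[int, int]
) -> tuple[int, int]:
    """Map a point on the resized screenshot back to real screen pixels."""
    x = min(max(x, 0), resized[0])
    y = min(max(y, 0), resized[1])
    return round(x * original[0] / resized[0]), round(y * original[1] / resized[1])


def prune_images(history: list[dict[str, Any]], keep: int) -> list[dict[str, Any]]:
    """Replace all but the newest `keep` images with a short text placeholder."""
    # Hypothetical history shape: each item has a "type" of "image" or "text".
    image_indexes = [i for i, item in enumerate(history) if item["type"] == "image"]
    drop = set(image_indexes[: max(0, len(image_indexes) - keep)])
    placeholder = {"type": "text", "text": "[screenshot removed]"}
    return [placeholder if i in drop else item for i, item in enumerate(history)]
```

Pruning rewrites earlier turns, which can invalidate a cached prompt prefix, so it may be cheaper to prune in occasional batches than on every step.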

[Go to Computer Use Best Practices Quickstart](./computer-use-best-practices)

### Browser Use Demo

A complete reference implementation for browser automation powered by Claude. This project demonstrates how to give Claude the ability to navigate websites, inspect and interact with DOM elements, extract content, and fill forms using a custom Playwright-backed browser tool.

[Go to Browser Use Demo Quickstart](./browser-use-demo)

### Browser Toolset Quickstart

A minimal CDP example of Claude's browser toolset (`browser_toolset_20260801`), in Python and TypeScript. It has a small driver for one Chromium tab over the Chrome DevTools Protocol, a script that runs the driver with the tool runner, and a script that exercises it without a model. It shows the interface and is not production code.
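
To give a sense of what such a driver sends, the sketch below builds CDP command messages. The `id`/`method`/`params` envelope and `Input.dispatchMouseEvent` come from the protocol itself; the helpers `cdp_command` and `click_commands` are hypothetical, and the WebSocket connection that would carry the messages is left out.

```python
import itertools
import json
from typing import Any

# Each command needs a unique id; the browser echoes it back in the response.
_ids = itertools.count(1)


def cdp_command(method: str, **params: Any) -> str:
    """Serialize one CDP command (hypothetical helper)."""
    return json.dumps({"id": next(_ids), "method": method, "params": params})


def click_commands(x: float, y: float) -> list[str]:
    """A left click is a press followed by a release at the same point."""
    return [
        cdp_command(
            "Input.dispatchMouseEvent",
            type=event_type, x=x, y=y, button="left", clickCount=1,
        )
        for event_type in ("mousePressed", "mouseReleased")
    ]
```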

[Go to Browser Toolset Quickstart](./browser-toolset)

### Computer Toolset Quickstart

A minimal VNC example of Claude's computer toolset (`computer_toolset_20260801`), in Python and TypeScript. It has a small driver for one desktop over VNC (the RFB protocol, no VNC library), a script that runs the driver with the tool runner, and a script that exercises it without a model. It shows the interface and is not production code.
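
RFB input messages are small, fixed-size binary records. The sketch below encodes the `PointerEvent` and `KeyEvent` messages as laid out in RFC 6143; the function names are hypothetical, and the handshake and socket handling are omitted.

```python
import struct


def pointer_event(x: int, y: int, button_mask: int = 0) -> bytes:
    """Type 5: button mask (U8), then x and y (U16), all big-endian."""
    return struct.pack(">BBHH", 5, button_mask, x, y)


def key_event(keysym: int, down: bool) -> bytes:
    """Type 4: down flag (U8), two padding bytes, then the keysym (U32)."""
    return struct.pack(">BBxxI", 4, int(down), keysym)


def left_click(x: int, y: int) -> bytes:
    """Hypothetical helper: bit 0 of the mask is the left button; press, then release."""
    return pointer_event(x, y, 0b1) + pointer_event(x, y, 0)
```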

[Go to Computer Toolset Quickstart](./computer-toolset)

### Autonomous Coding Agent

An autonomous coding agent powered by the Claude Agent SDK. This project demonstrates a two-agent pattern (initializer + coding agent) that can build complete applications over multiple sessions, with progress persisted via git and a feature list that the agent works through incrementally.
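
The feature list is what lets a fresh session resume where the last one stopped. A minimal sketch, assuming a JSON file of `{"name", "done"}` records; the file name, fields, and helpers are hypothetical, and the git commit that would persist each update is omitted.

```python
import json
import tempfile
from pathlib import Path
from typing import Any, Optional


def next_feature(path: Path) -> Optional[dict[str, Any]]:
    """Return the first unfinished feature, or None when all are done."""
    features = json.loads(path.read_text())
    return next((f for f in features if not f["done"]), None)


def mark_done(path: Path, name: str) -> None:
    """Record completion on disk so a later session can pick up from here."""
    features = json.loads(path.read_text())
    for feature in features:
        if feature["name"] == name:
            feature["done"] = True
    path.write_text(json.dumps(features, indent=2))


with tempfile.TemporaryDirectory() as tmp:
    path = Path(tmp) / "features.json"  # hypothetical file name and schema
    # The initializer writes the list once.
    path.write_text(json.dumps([
        {"name": "login", "done": False},
        {"name": "search", "done": False},
    ]))
    # One coding session finishes a feature; the next reads only the file.
    first = next_feature(path)
    mark_done(path, first["name"])
    second = next_feature(path)
```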

[Go to Autonomous Coding Agent Quickstart](./autonomous-coding)

### Pull Request Review Crew

A crew of agents on the Claude Agent SDK that reviews each pull request. This project demonstrates how to split code review into steps (find, prove, fix, and review), each with its own agent and prompt, while plain code decides which results stand: every finding needs a failing test that the crew's code runs, and every fix must make that test pass. The crew rates each change's risk, leaves one comment with its fixes, and runs in GitHub Actions or from the command line.
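
The rule that plain code, not a model, decides the outcome can be sketched as a small gate. This is a simplification: a test is modeled as a function returning `True` on pass, and `judge`, its verdict strings, and the sample bug are all hypothetical.

```python
from typing import Any, Callable, Optional

Code = Callable[..., Any]


def judge(test: Callable[[Code], bool], original: Code, fixed: Optional[Code]) -> str:
    """Hypothetical gate: keep only what the test results support."""
    if test(original):
        return "dropped"  # The test passes on the original code, so no bug was proven.
    if fixed is None or not test(fixed):
        return "finding only"  # The bug is proven, but no fix passes the test.
    return "finding with fix"


# Hypothetical example: an off-by-one error and its fix.
def buggy_last(items: list[int]) -> int:
    return items[len(items) - 2]


def fixed_last(items: list[int]) -> int:
    return items[-1]


def returns_last(fn: Code) -> bool:
    return fn([1, 2, 3]) == 3


verdict = judge(returns_last, buggy_last, fixed_last)
```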

[Go to Pull Request Review Crew Quickstart](./pr-review-crew)

### Managed Agents: Chat SDK

A browser chat app powered by Claude Managed Agents and Vercel's Chat SDK. This project demonstrates how to pair a chat surface with one persistent Managed Agents session per conversation: a research analyst agent gathers information with web search and streams its brief token by token while a live feed shows the tool calls. The same handler runs on Slack, Teams, Discord, Telegram, or WhatsApp by swapping the Chat SDK adapter.
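
The shape of "one session per conversation, any chat surface" might look like the sketch below. It uses neither the Chat SDK nor the Managed Agents API: `ChatBridge`, `create_session`, `stream_reply`, and `send` are hypothetical stand-ins, with `send` playing the role of the swappable adapter.

```python
import itertools
from typing import Callable, Iterable


class ChatBridge:
    """Hypothetical handler that reuses one session per conversation."""

    def __init__(
        self,
        create_session: Callable[[], str],
        stream_reply: Callable[[str, str], Iterable[str]],
    ) -> None:
        self._create_session = create_session
        self._stream_reply = stream_reply
        self.sessions: dict[str, str] = {}

    def handle(self, conversation_id: str, text: str, send: Callable[[str], None]) -> None:
        # Create a session on the first message only; later messages reuse it.
        if conversation_id not in self.sessions:
            self.sessions[conversation_id] = self._create_session()
        # Forward each token as it arrives; `send` is the only surface-specific part.
        for token in self._stream_reply(self.sessions[conversation_id], text):
            send(token)


# Fakes for illustration: numbered sessions and a reply that echoes the words.
counter = itertools.count(1)
bridge = ChatBridge(lambda: f"session-{next(counter)}", lambda _, text: text.split())
received: list[str] = []
bridge.handle("conv-a", "hello there", received.append)
bridge.handle("conv-a", "again", received.append)
```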

[Go to Managed Agents Chat SDK Quickstart](./managed-agents/chat-sdk)

### Managed Agents with CopilotKit and AG-UI

A personal finance assistant chat app built on a Claude Managed Agent and rendered with CopilotKit. This project demonstrates how to bridge a managed-agent session to the AG-UI protocol, stream replies token by token with event deltas, and render agent tool calls as interactive generative UI components in the chat.

[Go to Managed Agents with CopilotKit Quickstart](./managed-agents/copilot-kit-ag-ui)

### Managed Agents: Daily Brief

A scheduled agent that reads your Slack channels and GitHub pull requests each weekday and posts one short brief to Slack, built on Claude Managed Agents. This project demonstrates a deployment defined entirely as files applied with `ant apply` (agent, environment, two memory stores, vault, cron deployment), a read-only preferences store next to a read-write state store, and run steps designed to fail well unattended: per-source bookmarks, a ledger that prevents repeats, and a rule that a source that could not be read is reported as unreadable rather than as a quiet day.
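
These three safeguards fit together roughly as follows. A minimal sketch, assuming each source is a function that returns `(item_id, timestamp)` pairs newer than a bookmark and raises `OSError` when it cannot be read; `collect` and the sample sources are hypothetical.

```python
from typing import Callable

Fetch = Callable[[int], list[tuple[str, int]]]  # assumed source signature


def collect(
    sources: dict[str, Fetch], bookmarks: dict[str, int], ledger: set[str]
) -> tuple[list[str], list[str]]:
    """Return (new item ids, names of sources that could not be read)."""
    items: list[str] = []
    unreadable: list[str] = []
    for name, fetch in sources.items():
        try:
            fetched = fetch(bookmarks.get(name, 0))
        except OSError:
            # Leave the bookmark alone so the next run retries the same window.
            unreadable.append(name)
            continue
        for item_id, timestamp in fetched:
            if item_id not in ledger:  # Skip anything already reported.
                ledger.add(item_id)
                items.append(item_id)
            bookmarks[name] = max(bookmarks.get(name, 0), timestamp)
    return items, unreadable


# Hypothetical sources: one readable, one failing.
def slack(since: int) -> list[tuple[str, int]]:
    return [(i, t) for i, t in [("msg-1", 5), ("msg-2", 7)] if t > since]


def github(since: int) -> list[tuple[str, int]]:
    raise ConnectionError("unreachable")


bookmarks: dict[str, int] = {}
items, unreadable = collect({"slack": slack, "github": github}, bookmarks, {"msg-1"})
```

It is likely safest to save the updated bookmarks and ledger only after the brief has been posted, so that a failed post does not hide items from the next run.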

[Go to Managed Agents Daily Brief Quickstart](./managed-agents/daily-brief)

### Managed Agents: Knowledge Wiki

A deal-room knowledge wiki built with Claude Managed Agents. This project demonstrates how to distill a document corpus once into a versioned memory-store knowledge wiki (using one dynamic workflow run that extracts, resolves, and consolidates), then answer repeated analyst questions from the wiki with provenance on every fact and at a lower per-question cost than raw-document search. The worked example is a real M&A data room fetched from public SEC EDGAR filings.
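
Building the wiki is an upfront cost that the cheaper questions have to repay. A rough break-even sketch, assuming a fixed build cost and constant per-question costs; the function is hypothetical and the numbers are made up for illustration, not measured from the project.

```python
def break_even_questions(build_cost: int, raw_cost: int, wiki_cost: int) -> int:
    """Smallest n where build_cost + n * wiki_cost < n * raw_cost.

    Assumes constant per-question costs in whole units (for example, cents).
    """
    saving = raw_cost - wiki_cost
    if saving <= 0:
        raise ValueError("the wiki never pays off without a per-question saving")
    # The inequality reduces to n > build_cost / saving.
    return build_cost // saving + 1


# Hypothetical figures: 25 questions tie at 1250, so the 26th is the first win.
n = break_even_questions(build_cost=1000, raw_cost=50, wiki_cost=10)
```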

[Go to Managed Agents Knowledge Wiki Quickstart](./managed-agents/knowledge-wiki)

### Managed Agents: Linear

An agent you can @mention or assign in Linear, backed by a Claude Managed Agent. This project demonstrates a stateless webhook bridge on Linear's Agent Platform: an `AgentSessionEvent` creates a Managed Agents session with the Linear session and organization IDs stored in session metadata, and the `session.status_idled` webhook reads that metadata back to post the reply as a comment. It installs through Linear OAuth with `actor=app`.

[Go to Managed Agents Linear Quickstart](./managed-agents/linear)

### Managed Agents: MCP Server (TypeScript)

An MCP server that exposes the Claude Managed Agents Sessions API as nine tools. This project demonstrates how to let Claude Desktop, Claude Code, or claude.ai drive the agents already in your workspace: list them, start a session, send a message, and wait for the reply, over stdio or Streamable HTTP. One tool, `wait_for_idle`, turns the session's event stream into a single request/response call, and an agent allowlist limits what a bearer-token holder can reach.
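
The idea behind `wait_for_idle` and the allowlist can be sketched without MCP or the Sessions API. The event types (`message`, `idle`), their fields, and the helpers `collect_until_idle` and `is_allowed` are hypothetical and do not reflect the real event schema or the tool's signature.

```python
from typing import Iterable


def collect_until_idle(events: Iterable[dict[str, str]]) -> str:
    """Consume a stream of events and return one reply once the session is idle."""
    parts: list[str] = []
    for event in events:  # Hypothetical event shape: {"type": ..., "text": ...}
        if event["type"] == "message":
            parts.append(event["text"])
        elif event["type"] == "idle":
            return "".join(parts)
    # The stream closed early, so the collected text may be incomplete.
    raise ConnectionError("stream ended before the session went idle")


def is_allowed(agent_id: str, allowlist: frozenset[str]) -> bool:
    """A valid bearer token still reaches only the agents named here."""
    return agent_id in allowlist


reply = collect_until_idle([
    {"type": "message", "text": "All "},
    {"type": "tool_call"},  # Other event types are ignored.
    {"type": "message", "text": "done."},
    {"type": "idle"},
])
```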

[Go to Managed Agents MCP Server (TypeScript) Quickstart](./managed-agents/mcp-server-typescript)

### Managed Agents: Road Trip Planner

A national-park road trip planner built directly on a Claude Managed Agents session, in Next.js with no chat framework and no database. This project demonstrates four API features on one screen: token-by-token streaming with `event_deltas` on the session event stream, vault credentials injected at a specific request location (`injection_location`), a per-session model override with `agent_with_overrides`, and a `multiagent` coordinator that hands its draft to a reviewer agent in a session thread.

[Go to Managed Agents Road Trip Planner Quickstart](./managed-agents/roadtrip-planner)

### Managed Agents: Sentry

A scheduled Sentry triage agent built on Claude Managed Agents. This project demonstrates a deployment that starts a session on a cron schedule with no host process, Sentry's Agent Plugin for guided setup, and a refreshable MCP OAuth credential persisted in a vault for issue triage and Seer root-cause analysis.

[Go to Managed Agents Sentry Quickstart](./managed-agents/sentry)

### Managed Agents: Sentry Autofix

An agent that fixes production errors by pull request, built with Claude Managed Agents and the Sentry MCP server. This project demonstrates a webhook-driven session per Sentry issue: the agent reads the stack trace and Seer's root-cause analysis, reproduces the bug with a failing test in a mounted GitHub repository, and pushes a branch. The host then opens the pull request through a custom tool, so a person reviews every fix. Setup runs in Claude Code with Sentry's Agent Plugin. Credentials stay in a vault outside the sandbox, the sandbox has no route to the open internet, and each session has a hard spend cap.

[Go to Managed Agents Sentry Autofix Quickstart](./managed-agents/sentry-autofix)

### Managed Agents: Slack

A Slack bot backed by a Claude Managed Agent. This project demonstrates a stateless webhook bridge: an `@mention` creates a Managed Agents session with the channel and thread stored in session metadata, and the `session.status_idled` webhook reads that metadata back to post the reply in-thread. There is no database and no long-lived connection.
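
The bridge stays stateless because the reply address travels with the session. A minimal sketch, where the `session.status_idled` event name, its `{type, id}` payload, and the `slack_channel` and `slack_thread_ts` metadata keys come from the Slack quickstart; the mention fields, the handler names, and the `platform` dictionary (standing in for the remote session API) are hypothetical.

```python
from typing import Any, Callable

# Hypothetical stand-in for the remote service that stores sessions.
platform: dict[str, dict[str, Any]] = {}


def on_mention(mention: dict[str, str]) -> str:
    """Create a session and store the reply address in its metadata."""
    session_id = f"session-{len(platform) + 1}"
    platform[session_id] = {
        "prompt": mention["text"],
        "metadata": {
            "slack_channel": mention["channel"],
            "slack_thread_ts": mention["thread"],
        },
    }
    return session_id  # The bridge itself keeps nothing.


def on_webhook(event: dict[str, str], post: Callable[[str, str, str], None]) -> None:
    """When the session idles, read the metadata back and reply in-thread."""
    if event["type"] != "session.status_idled":
        return
    session = platform[event["id"]]
    metadata = session["metadata"]
    post(metadata["slack_channel"], metadata["slack_thread_ts"], session["reply"])


posted: list[tuple[str, str, str]] = []
sid = on_mention({"text": "status?", "channel": "C1", "thread": "T1"})
platform[sid]["reply"] = "All green."  # Simulates the agent finishing its work.
on_webhook(
    {"type": "session.status_idled", "id": sid},
    lambda channel, thread, text: posted.append((channel, thread, text)),
)
```

A real bridge should also verify that incoming webhooks are authentic before acting on them; that step is left out here.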

[Go to Managed Agents Slack Quickstart](./managed-agents/slack)

## General Usage

Each quickstart project comes with its own README and setup instructions. Generally, you'll follow these steps:

1. Clone this repository
2. Navigate to the specific quickstart directory
3. Install the required dependencies
4. Set up your Claude API key as an environment variable
5. Run the quickstart application
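
A missing key is easier to catch before step 5 than during it. The check below is a small sketch, assuming the variable is named `ANTHROPIC_API_KEY` (the name Anthropic's SDKs read by default); confirm the name in the quickstart's own README. The `has_api_key` helper is hypothetical.

```python
import os
from typing import Mapping


def has_api_key(env: Mapping[str, str], name: str = "ANTHROPIC_API_KEY") -> bool:
    """Return True if the variable (assumed name) is set and not blank."""
    return bool(env.get(name, "").strip())


if __name__ == "__main__":
    # Report presence only; never print the key itself.
    print("API key found" if has_api_key(os.environ) else "API key missing")
```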

## Explore Further

To deepen your understanding of working with Claude and the Claude API, check out these resources:

- [Claude API Documentation](https://docs.claude.com)
- [Claude Cookbooks](https://github.com/anthropics/claude-cookbooks) - A collection of code snippets and guides for common tasks
- [Claude API Fundamentals Course](https://github.com/anthropics/courses/tree/master/anthropic_api_fundamentals)

## Contributing

We welcome contributions to the Claude Quickstarts repository! If you have ideas for new quickstart projects or improvements to existing ones, please open an issue or submit a pull request.

## Community and Support

- Join our [Anthropic Discord community](https://www.anthropic.com/discord) for discussions and support
- Check out the [Anthropic support documentation](https://support.anthropic.com) for additional help

## License

This project is licensed under the MIT License. See the [LICENSE](LICENSE) file for details.
